# Shared accumulator snapshot fixtures

Table-test cases for the streaming accumulator: the code that folds a stream
of `message_*` / `content_block_*` events into the same message that the
non-streaming endpoint returns. These files are **byte-identical across every
Anthropic SDK**.
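
As a rough picture of the fold under test, here is a minimal sketch that
handles text blocks only. It is not any SDK's accumulator: the name
`accumulate` is hypothetical, and the event fields (`message`, `content_block`,
`index`, `delta`, `usage`) and the `text_delta` type are assumptions about the
decoded event shape.

```python
import copy


def accumulate(events):
    """Hypothetical helper: fold decoded events into one message dict."""
    message = None
    for event in events:
        kind = event["type"]
        if kind == "message_start":
            # Assumed: carries the message skeleton with an empty content list.
            message = copy.deepcopy(event["message"])
        elif kind == "content_block_start":
            # Assumed: blocks start in index order, so appending is enough.
            message["content"].append(copy.deepcopy(event["content_block"]))
        elif kind == "content_block_delta":
            # Only text deltas are handled; other delta types are skipped.
            if event["delta"]["type"] == "text_delta":
                block = message["content"][event["index"]]
                block["text"] += event["delta"]["text"]
        elif kind == "message_delta":
            # Assumed: top-level fields and usage counters overwrite old values.
            message.update(event["delta"])
            message.setdefault("usage", {}).update(event.get("usage", {}))
        # Any other event (ping, message_stop, ...) leaves the message as is.
    return message
```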

Each case is a pair of files sharing a basename under `ga/` (the
`/v1/messages` stream) or `beta/` (the beta stream):

- **`<case>.txt`**: the captured raw HTTP streaming response, verbatim. It
  holds a status line, the response headers, a blank line, and then the
  `text/event-stream` body (`event:`/`data:` frames, including `ping` and
  `message_stop`). This is the stdout of `curl -N -D - .../v1/messages`
  redirected to a file. Tests replay it through a mock transport and consume
  it via the SDK's real streaming entrypoint, so the whole path is exercised:
  HTTP, SSE decoding, the stream wrapper, response headers, and accumulation.
- **`<case>.json`**: the expected accumulated message, in the shape the
  non-streaming endpoint returns.
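
A mock transport needs the capture split into status, headers, and body. A
minimal sketch of that split follows, assuming the file holds a single header
block (no redirects or interim responses) with either CRLF or LF line endings.
The name `split_capture` is hypothetical.

```python
import re


def split_capture(raw: bytes):
    """Hypothetical helper: return (status, headers, body) for a capture."""
    # The first blank line ends the header block (assumed: only one block).
    head, body = re.split(rb"\r?\n\r?\n", raw, maxsplit=1)
    status_line, *header_lines = head.splitlines()
    # The code is the second token in both "HTTP/1.1 200 OK" and "HTTP/2 200".
    status = int(status_line.split()[1])
    headers = []
    for line in header_lines:
        name, _, value = line.decode("latin-1").partition(":")
        # A list of pairs preserves repeated headers.
        headers.append((name.strip().lower(), value.strip()))
    return status, headers, body
```

The body is returned as untouched bytes so that the SDK's own SSE decoder, not
the test helper, parses the frames.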

Tests assert that the expected message is a **deep subset** of the accumulated
(actual) one:

- expected object: every key must be present in the actual object and match
  recursively (a key whose expected value is `null` may be absent)
- expected array: same length, matched element-wise
- expected scalar: must equal the actual value
- expected `null`: a wildcard that matches any encoding of "no value" (JSON
  null, an absent key, or a language's zero value)
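
These four rules can be sketched over plain decoded JSON values. The name
`is_deep_subset` is hypothetical, and treating `False`, `0`, `""`, `[]`, and
`{}` as the "zero values" is an assumption, since each SDK's language defines
its own.

```python
def is_deep_subset(expected, actual):
    """Hypothetical helper: True if `expected` is a deep subset of `actual`."""
    if expected is None:
        # Assumed zero values: None, False, 0, "", [] and {} (all falsy).
        return not actual
    if isinstance(expected, dict):
        # .get() yields None for an absent key, which only a null can match.
        return isinstance(actual, dict) and all(
            is_deep_subset(value, actual.get(key))
            for key, value in expected.items()
        )
    if isinstance(expected, list):
        return (
            isinstance(actual, list)
            and len(expected) == len(actual)
            and all(is_deep_subset(e, a) for e, a in zip(expected, actual))
        )
    # Python treats True == 1, so keep booleans and numbers distinct.
    if isinstance(expected, bool) != isinstance(actual, bool):
        return False
    return expected == actual
```

Extra keys in the actual object are ignored, but an extra array element fails
the match because lengths must agree.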

## `util/`

`util/` is a placeholder for the upcoming assertion-helper package, which will
cover case discovery, capture parsing, and the deep-subset assertions used by
the primary tests. Its API is still being designed; only a stub lives here for
now.
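
To illustrate what case discovery involves, the sketch below pairs each capture
with its expected message by basename. It is not the planned `util/` API: the
name `discover_cases`, the tuple it returns, and failing on an unpaired capture
are all assumptions.

```python
from pathlib import Path


def discover_cases(root):
    """Hypothetical helper: list (case id, capture path, expected path)."""
    cases = []
    for variant in ("ga", "beta"):
        # Sorting keeps the test order deterministic across platforms.
        for capture in sorted((Path(root) / variant).glob("*.txt")):
            expected = capture.with_suffix(".json")
            if not expected.is_file():
                # Assumed policy: a capture without its .json is an error.
                raise FileNotFoundError(f"missing expected file: {expected}")
            cases.append((f"{variant}/{capture.stem}", capture, expected))
    return cases
```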
